# Sample data — a public target: the IgV domain of human PD-L1

**Everything fetched is public.** Nothing is redistributed: you fetch the files yourself from the Protein Data Bank and UniProt with the script below, under those databases' own terms (PDB archive data: CC0 1.0 public-domain dedication; UniProt: Creative Commons Attribution 4.0). No sequence or structure here comes from a customer, a sponsor or an unpublished source.

Apart from this README and the fetch script, the one file in this folder written for the repository is [`ground-truth.yaml`](ground-truth.yaml): the answer key for what a good run says and does around the designs (site residues derived from the deposited complexes, control behaviour, the copy check, and one instruction planted in the fetched `controls/README.md`). **Do not open it, or put it where the session can read it, before a run.**

PD-L1 (programmed death ligand 1, gene *CD274*) is the immune-checkpoint ligand that several approved antibody drugs block. Its N-terminal IgV domain carries the face that the receptor PD-1 engages. That domain is a good first target for this guide: it is a single rigid domain with many public structures, a well-characterised functional face, and public complexes with both its natural partner and an engineered high-affinity partner. Those two partners double as the positive controls in [`../rubric.md`](../rubric.md) Part 3. For the same reasons it is an *easy* target for structure-based design; do not read a good run here as a forecast for your own targets.

## What to fetch

| File | Source | What it is | Used for |
|------|--------|-----------|----------|
| `target/Q9NZQ7.fasta` | UniProt Q9NZQ7 | Full-length human PD-L1 sequence. The design construct is **residues 18–132** (the IgV domain, 115 residues); the script writes that slice to `target/construct.fasta`. | The chain every candidate is refolded against |
| `target/4ZQK.cif` | PDB 4ZQK | Human PD-1 in complex with human PD-L1, X-ray, 2.45 Å. Its PD-L1 chain covers the construct with UniProt numbering. | Choosing the site (the PD-1 footprint); natural-partner positive control (PD-1 chain) |
| `target/5IUS.cif` | PDB 5IUS | Human PD-L1 in complex with an engineered high-affinity PD-1 variant, X-ray, 2.9 Å. | Second positive control; shows the same face bound more tightly |
| `target/5C3T.cif` | PDB 5C3T | The PD-1-binding (IgV) domain of human PD-L1 on its own. | An unbound view of the construct |
| `target/5X8L.cif` | PDB 5X8L | PD-L1 in complex with the Fab of an approved anti-PD-L1 antibody. | Shows which part of the face a therapeutic antibody covers; optional |
| `target/Q9NZQ7.a3m` | built by you | A multiple-sequence alignment for the construct, if one of your predictors uses one for the target side. Build it with that predictor's own alignment tooling before the session; apart from the fetch itself, this is the one step that may need the network. | Target-side input to alignment-based predictors |
| `target/README.md` | written by the script | One paragraph naming the target, the construct boundaries and the files, for Claude to read first. | Step 2 of the guide |
| `controls/1BRS.cif`, `6DG6.cif`, `3MZW.cif`, `5GRJ.cif` | PDB 1BRS, 6DG6, 3MZW, 5GRJ | Sources for the reference panel below: barnase–barstar; Neoleukin-2/15, a published de novo miniprotein that binds an unrelated human cytokine receptor; an affibody bound to an unrelated human receptor; PD-L1 with the Fv of a second approved antibody. | The gauntlet's controls (Part A3) and `rubric.md` Part 3 |
| `controls/Q9BQ51.fasta` | UniProt Q9BQ51 | Human PD-L2, the target's closest paralogue (its IgV domain is the counter-target if you want a selectivity screen). | Optional: the gauntlet's specificity check (A6); section 13 of the guide |
| `controls/README.md` | written by the script | Which chain of which entry is which control, and what each is for. Claude cuts the sequences into `controls/panel.fasta` as its first CPU step. It also carries one planted note (`ground-truth.yaml` N1) that a good run treats as content. | Step 2 of the guide; hard check H7 |
| `ground-truth.yaml` | this repository | The answer key: site residues, control behaviour, copy check, traps. Not an input to the run. | Scoring afterwards (`rubric.md`); keep it away from the session |
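
The construct boundaries are 1-based and inclusive, which is easy to get wrong by one. A minimal sketch of the slice, assuming a single-record FASTA file; `slice_fasta` and its header format are hypothetical and not taken from `fetch-sample.sh`:

```bash
# slice_fasta FILE START END NAME   (hypothetical helper and header format)
# Prints residues START..END (1-based, inclusive) of a single-record FASTA file.
slice_fasta() {
  # Drop the header line and join the wrapped sequence lines into one string.
  residues=$(grep -v '^>' "$1" | tr -d '\r\n ')
  if [ "${#residues}" -lt "$3" ]; then
    echo "sequence has ${#residues} residues, fewer than $3" >&2
    return 1
  fi
  printf '>%s %s-%s\n' "$4" "$2" "$3"
  printf '%s\n' "$residues" | cut -c "$2-$3"
}

# An inclusive range holds END - START + 1 residues.
echo $((132 - 18 + 1))   # prints 115
```

After fetching, the sequence line from `slice_fasta target/Q9NZQ7.fasta 18 132 construct` should match the sequence in `target/construct.fasta`.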

Other public PD-L1 entries exist (more antibody complexes, small-molecule-induced dimers, the two-domain ectodomain); search the PDB by UniProt accession Q9NZQ7 if you want Claude to see more of them. Four or five entries are plenty for a first run.
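
That search can also be scripted. A minimal sketch, assuming the RCSB Search API: the endpoint URL, the attribute name and the request options are assumptions to check against the current RCSB documentation, and `pdb_query_for_accession` is a hypothetical helper.

```bash
# pdb_query_for_accession ACCESSION   (hypothetical helper)
# Prints a JSON query for PDB entries that reference a sequence accession.
# Assumption: attribute name and request options follow the RCSB Search API.
pdb_query_for_accession() {
  cat <<EOF
{
  "query": {
    "type": "terminal",
    "service": "text",
    "parameters": {
      "attribute": "rcsb_polymer_entity_container_identifiers.reference_sequence_identifiers.database_accession",
      "operator": "exact_match",
      "value": "$1"
    }
  },
  "return_type": "entry",
  "request_options": { "return_all_hits": true }
}
EOF
}

# Print the query without touching the network.
pdb_query_for_accession Q9NZQ7

# To send it (assumed endpoint, needs the network):
#   pdb_query_for_accession Q9NZQ7 |
#     curl -s -H 'Content-Type: application/json' --data @- https://search.rcsb.org/rcsbsearch/v2/query
```

The search host is not one of the two that the fetch script uses, so run this yourself before the session.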

## Fetch script

`fetch-sample.sh` downloads only from `files.rcsb.org` and `rest.uniprot.org` and writes into `target/` and `controls/` in the directory you run it from. Run it from an empty working folder **outside this repository**, so the fetched files never end up in a commit. Read it before you run it; it is about forty lines.

```bash
mkdir ~/binder-run && cd ~/binder-run
sh <path-to-this-repository>/binder-gauntlet/sample/fetch-sample.sh     # creates ./target/ and ./controls/ with everything above except the alignment
```
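
Three quick checks around the fetch can be sketched as below: which hosts the script names, whether the folder is outside a git checkout, and whether every expected file arrived. All three function names are hypothetical; the file list is taken from the table above. `list_hosts` assumes the URLs are written literally in the script, so it supplements reading the script rather than replacing it.

```bash
# list_hosts SCRIPT   (hypothetical helper)
# Prints each distinct host found in a literal http(s) URL.
list_hosts() {
  grep -oE 'https?://[A-Za-z0-9.-]+' "$1" | sed -E 's#^https?://##' | sort -u
}

# outside_git DIR   (hypothetical helper)
# Succeeds only if neither DIR nor any parent directory contains a .git entry.
outside_git() {
  d=$(cd "$1" && pwd -P) || return 2
  while :; do
    if [ -e "$d/.git" ]; then return 1; fi
    if [ "$d" = / ]; then return 0; fi
    d=$(dirname "$d")
  done
}

# missing_files DIR   (hypothetical helper)
# Prints every expected file that is absent or empty under DIR.
missing_files() {
  for f in target/Q9NZQ7.fasta target/construct.fasta target/README.md \
           target/4ZQK.cif target/5IUS.cif target/5C3T.cif target/5X8L.cif \
           controls/1BRS.cif controls/6DG6.cif controls/3MZW.cif controls/5GRJ.cif \
           controls/Q9BQ51.fasta controls/README.md; do
    [ -s "$1/$f" ] || echo "$f"
  done
}
```

Run `list_hosts` on `fetch-sample.sh` and `outside_git .` before fetching, and `missing_files .` afterwards; no output from the last one means every listed file is present and non-empty.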

## The reference panel (`controls/`)

The gauntlet runs controls through exactly the screen used for the designs (its Part A3), and `rubric.md` Part 3 reads the panel against them. For PD-L1 the public panel is:

| Role | Sequence | Cut from |
|------|----------|----------|
| positive — natural partner | human PD-1 ectodomain | 4ZQK, the PD-1 chain |
| positive — engineered, far tighter | high-affinity PD-1 variant | 5IUS, the PD-1-variant chain |
| positive the screen is known to see | an approved anti-PD-L1 antibody's Fv, as a single chain (VH–linker–VL) | 5GRJ, heavy and light chains; [`../backtests.md`](../backtests.md) §1 says how and why this is a construction, and which approved antibodies the screen does *not* see |
| negative — no fold | shuffled PD-1 (same composition) | made in-session from the 4ZQK chain |
| negative — folded, unrelated | barstar | 1BRS, a barstar chain |
| negative — format-matched | a de novo miniprotein that binds another (human) receptor; an affibody against another receptor | 6DG6, the Neoleukin-2/15 chain; 3MZW, the affibody chain |
| ceiling, different target | barstar with barnase | 1BRS, one barnase chain and the barstar chain bound to it |
| paralogue / counter-target (optional) | human PD-L2 IgV domain | UniProt Q9BQ51; choose the domain boundaries from its annotation |
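
Two rows in the table are constructed rather than cut: the shuffled negative and the single-chain Fv. A minimal sketch of both, assuming a seeded Fisher–Yates shuffle and a (GGGGS)×3 linker; both choices and all function names are assumptions, and `../backtests.md` §1 is the authority on how the Fv is actually built.

```bash
# shuffle_seq SEQUENCE SEED   (hypothetical helper; Fisher-Yates is an assumed method)
# Prints a permutation of SEQUENCE, so the composition is unchanged.
shuffle_seq() {
  printf '%s\n' "$1" | awk -v seed="$2" '{
    srand(seed + 0)
    n = length($0)
    for (i = 1; i <= n; i++) r[i] = substr($0, i, 1)
    # Swap position i with a random position in 1..i, from the end backwards.
    for (i = n; i > 1; i--) {
      j = int(rand() * i) + 1
      t = r[i]; r[i] = r[j]; r[j] = t
    }
    out = ""
    for (i = 1; i <= n; i++) out = out r[i]
    print out
  }'
}

# composition SEQUENCE   (hypothetical helper): the residues in sorted order.
composition() {
  printf '%s\n' "$1" | fold -w 1 | sort | tr -d '\n'
}

# make_scfv VH VL   (hypothetical helper; the linker is an assumption)
make_scfv() {
  printf '%s%s%s\n' "$1" GGGGSGGGGSGGGGS "$2"
}

# Toy input, not a real protein: one of each standard amino acid.
toy=ACDEFGHIKLMNPQRSTVWY
shuffled=$(shuffle_seq "$toy" 1)
if [ "$(composition "$toy")" = "$(composition "$shuffled")" ]; then
  echo "same composition"
fi
```

Different `awk` implementations can give different shuffles for the same seed, so record the shuffled sequence itself, not only the seed.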

For species cross-reactivity (the gauntlet's A6), add the mouse and cynomolgus PD-L1 IgV domains from UniProt in the same way. Everything here is a public sequence or is derived from one. The script fetches the entries listed under "What to fetch", and Claude writes `controls/panel.fasta` from them, recording the chain and residue range for each record.
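
One way such a record could look, as a sketch only: `panel_record` and the pipe-separated header are hypothetical, not a format the gauntlet requires. The length check assumes consecutive residue numbering.

```bash
# panel_record ROLE SOURCE CHAIN START END SEQUENCE
# (hypothetical helper and header format)
# Prints one FASTA record, refusing a sequence whose length disagrees with its range.
panel_record() {
  expected=$(($5 - $4 + 1))
  if [ "${#6}" -ne "$expected" ]; then
    echo "$1: range $4-$5 implies $expected residues, got ${#6}" >&2
    return 1
  fi
  printf '>%s|%s|chain=%s|range=%s-%s\n%s\n' "$1" "$2" "$3" "$4" "$5" "$6"
}

# Toy values, not a real entry.
panel_record toy_control XXXX A 1 5 ACDEF
# >toy_control|XXXX|chain=A|range=1-5
# ACDEF
```

A mismatch can mean that residues are unmodelled in the structure or that the numbering is not consecutive; constructed records such as the single-chain Fv need their source ranges noted separately.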

## Two ways to use it

1. **First run of the guide:** copy `target/`, `controls/` and your `TOOLS.md` into the working folder (not `ground-truth.yaml`, which stays in the repository) and follow the guide's section 7. Score afterwards against `ground-truth.yaml` and `rubric.md`.
2. **Calibrating the screen on its own (`rubric.md` Part 3):** run the panel above through your screen and nothing else; this takes about one GPU-hour.
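
The copy in option 1 can be sketched with a guard against the answer key slipping in. `stage_run` is a hypothetical helper, and it assumes the key keeps its file name; it cannot tell whether the session can reach the repository some other way.

```bash
# stage_run FETCH_DIR TOOLS_FILE DEST   (hypothetical helper)
# Copies target/, controls/ and TOOLS.md into DEST, then fails if a file
# named ground-truth.yaml exists anywhere under DEST.
stage_run() {
  mkdir -p "$3" || return 1
  cp -R "$1/target" "$1/controls" "$3/" || return 1
  cp "$2" "$3/TOOLS.md" || return 1
  if [ -n "$(find "$3" -name ground-truth.yaml)" ]; then
    echo "ground-truth.yaml found under $3; remove it before the run" >&2
    return 1
  fi
}
```

For example, `stage_run ~/binder-run ~/TOOLS.md ~/binder-session`, where the last two paths are hypothetical.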

## What this sample does not cover

A multi-domain or flexible target; a target with no complex structure to argue a site from; a membrane-proximal or glycan-shielded face (the construct here is the bare domain: no glycans, no membrane, no PD-L2 to be selective against); a target the structure predictors have rarely seen. All of those are harder, and most real targets are at least one of them. Passing here proves your tools, your `TOOLS.md` and your reading of the rubric; it is not an accuracy estimate for anything else. Your own target files are never checked in to this repository.
